# csharp-lsp

C# language server for Claude Code, providing code intelligence and diagnostics.

## Supported Extensions
`.cs`

## Installation

### Via .NET tool (recommended)
```bash
dotnet tool install --global csharp-ls
```
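
If the command is not found after installing, the global tool directory may be missing from `PATH`. Here is a minimal sketch for Linux and macOS, assuming the default tool location (`$HOME/.dotnet/tools`), an executable named `csharp-ls`, and that the server is looked up on `PATH`. The `DOTNET_TOOLS_DIR` variable is a hypothetical name used only for this example.

```bash
# Hypothetical variable; assumes the default global tool directory on Linux/macOS
DOTNET_TOOLS_DIR="$HOME/.dotnet/tools"

# Append the directory to PATH only if it is not already there
case ":$PATH:" in
  *":$DOTNET_TOOLS_DIR:"*) ;;
  *) export PATH="$PATH:$DOTNET_TOOLS_DIR" ;;
esac

# Report whether the executable (assumed to be named csharp-ls) now resolves
if command -v csharp-ls >/dev/null 2>&1; then
  echo "csharp-ls found at $(command -v csharp-ls)"
else
  echo "csharp-ls not found on PATH"
fi
```

The `export` only affects the current shell; add it to your shell profile to make it persistent.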

### Via Homebrew (macOS)
```bash
brew install csharp-ls
```

## Requirements
- .NET SDK 6.0 or later
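
One way to check this requirement is to compare the major version printed by `dotnet --version` against 6. This is a minimal sketch that assumes a `MAJOR.MINOR.PATCH` version string; `sdk_is_supported` is a hypothetical helper, not part of the .NET CLI.

```bash
# Hypothetical helper: succeeds when the major version is 6 or later
sdk_is_supported() {
  major="${1%%.*}"            # keep the text before the first dot
  case "$major" in
    ''|*[!0-9]*) return 1 ;;  # reject empty or non-numeric input
  esac
  [ "$major" -ge 6 ]
}

# Assumes `dotnet --version` prints a MAJOR.MINOR.PATCH string
if command -v dotnet >/dev/null 2>&1 && sdk_is_supported "$(dotnet --version 2>/dev/null)"; then
  echo ".NET SDK requirement met"
else
  echo ".NET SDK 6.0 or later not found"
fi
```

`dotnet --version` reports the SDK selected for the current directory, which a `global.json` file can pin; `dotnet --list-sdks` shows every installed SDK.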

## More Information
- [csharp-ls GitHub](https://github.com/razzmatazz/csharp-language-server)
- [.NET SDK Download](https://dotnet.microsoft.com/download)
